# ⚠️ This is a Mirror Repository

This repository is an automated mirror of the `base-action` directory from [anthropics/claude-code-action](https://github.com/anthropics/claude-code-action).

**Do not submit PRs or issues to this repository.** Instead, please contribute to the main repository:

- 🐛 [Report issues](https://github.com/anthropics/claude-code-action/issues)
- 🔧 [Submit pull requests](https://github.com/anthropics/claude-code-action/pulls)
- 📖 [View documentation](https://github.com/anthropics/claude-code-action#readme)

---

# Claude Code Base Action

This GitHub Action runs [Claude Code](https://www.anthropic.com/claude-code) inside your GitHub Actions workflows. Use it to build custom workflows on top of Claude Code.

If you only want to tag @claude in issues and PRs with no custom setup, [check out the Claude Code action and GitHub app](https://github.com/anthropics/claude-code-action).

## Trust model

This action is a thin wrapper that installs and runs Claude Code with the inputs you provide. It does **not** enforce any trust boundaries on its own. Running this action in a directory is equivalent to running Claude Code in that directory: Claude reads project-level configuration (`.claude/`, `CLAUDE.md`, `.mcp.json`, etc.) from the working directory, and the action's own setup steps run from there as well.

**The caller is responsible for ensuring the working directory and prompt are trusted.** If your workflow processes untrusted input (issues, fork pull requests, external comments), use [`anthropics/claude-code-action`](https://github.com/anthropics/claude-code-action) instead. It provides actor permission checks, restores project configuration from the base ref in PR contexts, and is the supported path for those scenarios.

See [Claude Code's security documentation](https://docs.anthropic.com/en/docs/claude-code/security) and the [GitHub Actions guidance on `pull_request_target`](https://securitylab.github.com/research/github-actions-preventing-pwn-requests/) for background.
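
One way to keep both the working directory and the prompt trusted is to run only on events that contributors with write access control. Here is a minimal sketch, assuming your default branch is `main` and that everything merged into it has been reviewed. The workflow name and prompt are illustrative.

```yaml
name: Trusted Claude Run

on:
  workflow_dispatch: # Manual runs require write access to the repository
  push:
    branches: [main] # Assumption: main only contains reviewed code

permissions:
  contents: read # Keep GITHUB_TOKEN read-only for this job

jobs:
  summarize:
    runs-on: ubuntu-latest
    steps:
      - uses: actions/checkout@v6

      - name: Run Claude Code on trusted content
        uses: anthropics/claude-code-base-action@beta
        with:
          # A fixed prompt: no issue, PR, or comment text is interpolated here
          prompt: "Summarize the structure of this repository"
          claude_args: '--allowedTools "Read,Glob,Grep"'
          anthropic_api_key: ${{ secrets.ANTHROPIC_API_KEY }}
```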

## Usage

Add one of the following steps to a job in your workflow file:

```yaml
# Using a direct prompt
- name: Run Claude Code with direct prompt
  uses: anthropics/claude-code-base-action@beta
  with:
    prompt: "Your prompt here"
    claude_args: '--allowedTools "Bash(git:*),Read,Glob,Grep"'
    anthropic_api_key: ${{ secrets.ANTHROPIC_API_KEY }}

# Or using a prompt from a file
- name: Run Claude Code with prompt file
  uses: anthropics/claude-code-base-action@beta
  with:
    prompt_file: "/path/to/prompt.txt"
    claude_args: '--allowedTools "Bash(git:*),Read,Glob,Grep"'
    anthropic_api_key: ${{ secrets.ANTHROPIC_API_KEY }}

# Or limiting the conversation turns
- name: Run Claude Code with limited turns
  uses: anthropics/claude-code-base-action@beta
  with:
    prompt: "Your prompt here"
    claude_args: |
      --allowedTools "Bash(git:*),Read,Glob,Grep"
      --max-turns 5
    anthropic_api_key: ${{ secrets.ANTHROPIC_API_KEY }}

# Using custom system prompts
- name: Run Claude Code with custom system prompt
  uses: anthropics/claude-code-base-action@beta
  with:
    prompt: "Build a REST API"
    claude_args: |
      --system-prompt "You are a senior backend engineer. Focus on security, performance, and maintainability."
      --allowedTools "Bash(git:*),Read,Glob,Grep"
    anthropic_api_key: ${{ secrets.ANTHROPIC_API_KEY }}

# Or appending to the default system prompt
- name: Run Claude Code with appended system prompt
  uses: anthropics/claude-code-base-action@beta
  with:
    prompt: "Create a database schema"
    claude_args: |
      --append-system-prompt "After writing code, be sure to code review yourself."
      --allowedTools "Bash(git:*),Read,Glob,Grep"
    anthropic_api_key: ${{ secrets.ANTHROPIC_API_KEY }}

# Using custom environment variables
- name: Run Claude Code with custom environment variables
  uses: anthropics/claude-code-base-action@beta
  with:
    prompt: "Deploy to staging environment"
    settings: |
      {
        "env": {
          "ENVIRONMENT": "staging",
          "API_URL": "https://api-staging.example.com",
          "DEBUG": "true"
        }
      }
    claude_args: '--allowedTools "Bash(git:*),Read,Glob,Grep"'
    anthropic_api_key: ${{ secrets.ANTHROPIC_API_KEY }}

# Using a fallback model to handle API errors
- name: Run Claude Code with fallback model
  uses: anthropics/claude-code-base-action@beta
  with:
    prompt: "Review and fix TypeScript errors"
    claude_args: |
      --model "claude-opus-4-1-20250805"
      --fallback-model "claude-sonnet-4-20250514"
      --allowedTools "Bash(git:*),Read,Glob,Grep"
    anthropic_api_key: ${{ secrets.ANTHROPIC_API_KEY }}

# Using an OAuth token instead of an API key
- name: Run Claude Code with OAuth token
  uses: anthropics/claude-code-base-action@beta
  with:
    prompt: "Update dependencies"
    claude_args: '--allowedTools "Bash(git:*),Read,Glob,Grep"'
    claude_code_oauth_token: ${{ secrets.CLAUDE_CODE_OAUTH_TOKEN }}
```

### Workload Identity Federation

Instead of a static API key or OAuth token, you can authenticate via [Workload Identity Federation](https://platform.claude.com/docs/en/manage-claude/workload-identity-federation): the action fetches the workflow's GitHub OIDC token, and the Claude Code CLI exchanges it for a short-lived access token. This requires the `id-token: write` permission on the job:

```yaml
permissions:
  contents: read
  id-token: write

steps:
  - name: Run Claude Code with workload identity federation
    uses: anthropics/claude-code-base-action@beta
    with:
      prompt: "Your prompt here"
      anthropic_federation_rule_id: fdrl_xxxxxxxxxxxx
      anthropic_organization_id: 00000000-0000-0000-0000-000000000000
      anthropic_service_account_id: svac_xxxxxxxxxxxx
```

Do not set `anthropic_api_key` or `claude_code_oauth_token` alongside the federation inputs. A static credential takes precedence, so federation will not be used.
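
To avoid hard-coding the IDs, you could read them from repository variables and add the optional `anthropic_workspace_id` input. This is a sketch that assumes the job already has `id-token: write`; the variable names under `vars` are hypothetical and must match whatever you define in your repository settings.

```yaml
- name: Run Claude Code with federation IDs from repository variables
  uses: anthropics/claude-code-base-action@beta
  with:
    prompt: "Your prompt here"
    # Hypothetical variable names; define them under Settings > Secrets and variables > Actions
    anthropic_federation_rule_id: ${{ vars.ANTHROPIC_FEDERATION_RULE_ID }}
    anthropic_organization_id: ${{ vars.ANTHROPIC_ORGANIZATION_ID }}
    anthropic_service_account_id: ${{ vars.ANTHROPIC_SERVICE_ACCOUNT_ID }}
    anthropic_workspace_id: ${{ vars.ANTHROPIC_WORKSPACE_ID }}
    # No anthropic_api_key or claude_code_oauth_token, so federation is used
```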

## Inputs

| Input                            | Description                                                                                                             | Required | Default       |
| -------------------------------- | ----------------------------------------------------------------------------------------------------------------------- | -------- | ------------- |
| `prompt`                         | The prompt to send to Claude Code                                                                                       | No\*     | `''`          |
| `prompt_file`                    | Path to a file containing the prompt to send to Claude Code                                                             | No\*     | `''`          |
| `settings`                       | Claude Code settings as a JSON string or path to a settings JSON file                                                   | No       | `''`          |
| `claude_args`                    | Additional arguments to pass directly to the Claude CLI                                                                 | No       | `''`          |
| `anthropic_api_key`              | Anthropic API key for direct Anthropic API authentication                                                               | No       | `''`          |
| `claude_code_oauth_token`        | Claude Code OAuth token as an alternative to an Anthropic API key                                                       | No       | `''`          |
| `anthropic_federation_rule_id`   | Workload identity federation rule ID (fdrl\_...). Requires `id-token: write` permission                                 | No       | `''`          |
| `anthropic_organization_id`      | Anthropic organization UUID used for workload identity federation                                                       | No       | `''`          |
| `anthropic_service_account_id`   | Service account ID (svac\_...) the federated token acts as                                                              | No       | `''`          |
| `anthropic_workspace_id`         | Workspace ID (wrkspc\_...) for federation                                                                               | No       | `''`          |
| `anthropic_oidc_audience`        | Audience for the GitHub OIDC token request                                                                              | No       | `''`          |
| `use_bedrock`                    | Use Amazon Bedrock with OIDC authentication                                                                             | No       | `'false'`     |
| `use_vertex`                     | Use Google Vertex AI with OIDC authentication                                                                           | No       | `'false'`     |
| `use_foundry`                    | Use Microsoft Foundry with OIDC authentication                                                                          | No       | `'false'`     |
| `use_node_cache`                 | Enable Node.js dependency caching for projects with lock files                                                          | No       | `'false'`     |
| `path_to_claude_code_executable` | Path to a custom Claude Code executable. A name without a slash is looked up on `PATH` only                             | No       | `''`          |
| `path_to_bun_executable`         | Path to a custom Bun executable                                                                                         | No       | `''`          |
| `show_full_output`               | Show full JSON output (⚠️ May expose secrets - see [security docs](../docs/security.md#️-full-output-security-warning)) | No       | `'false'`\*\* |
| `plugins`                        | Newline-separated Claude Code plugin names to install                                                                   | No       | `''`          |
| `plugin_marketplaces`            | Newline-separated plugin marketplace Git URLs to install                                                                | No       | `''`          |

\*Either `prompt` or `prompt_file` must be provided, but not both.

\*\*`show_full_output` is automatically enabled when GitHub Actions debug mode is active. See [security documentation](../docs/security.md#️-full-output-security-warning) for important security considerations.
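
As a sketch of how these inputs combine, the steps here build a prompt at runtime, pass it through `prompt_file`, and install a plugin. The marketplace URL and plugin name are hypothetical placeholders, and the `name@marketplace` form is an assumption to check against your marketplace.

```yaml
- uses: actions/checkout@v6
  with:
    fetch-depth: 20 # Fetch enough history for the git log call

- name: Build the prompt file
  run: |
    # Write a fixed instruction followed by recent commit subjects
    {
      echo "Summarize the following commits as release notes:"
      git log --oneline -n 20
    } > "$RUNNER_TEMP/prompt.txt"

- name: Run Claude Code with a generated prompt and a plugin
  uses: anthropics/claude-code-base-action@beta
  with:
    prompt_file: ${{ runner.temp }}/prompt.txt # Do not also set prompt
    # Hypothetical marketplace URL and plugin name (one entry per line)
    plugin_marketplaces: |
      https://github.com/example-org/example-marketplace.git
    plugins: |
      example-plugin@example-marketplace
    anthropic_api_key: ${{ secrets.ANTHROPIC_API_KEY }}
```

Anything written to the prompt file becomes part of the prompt, so only include content you trust.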

## Outputs

| Output              | Description                                                                                       |
| ------------------- | ------------------------------------------------------------------------------------------------- |
| `conclusion`        | Execution status of Claude Code ('success' or 'failure')                                          |
| `execution_file`    | Path to the JSON file containing the Claude Code execution log                                    |
| `structured_output` | JSON string containing structured output fields when `--json-schema` is provided in `claude_args` |
| `session_id`        | The Claude Code session ID that can be used with `--resume` to continue this conversation         |
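
The `conclusion` and `session_id` outputs can chain two runs into one conversation. A minimal sketch, assuming both steps run in the same job so the second run can find the first session on the runner; the step ID `plan` and the prompts are illustrative.

```yaml
- name: Plan the change
  id: plan # Hypothetical step ID, referenced by the next step
  uses: anthropics/claude-code-base-action@beta
  with:
    prompt: "Outline a plan for documenting the public API. Do not edit files."
    claude_args: '--allowedTools "Read,Glob,Grep"'
    anthropic_api_key: ${{ secrets.ANTHROPIC_API_KEY }}

- name: Continue the same conversation
  if: steps.plan.outputs.conclusion == 'success' # Skip if planning failed
  uses: anthropics/claude-code-base-action@beta
  with:
    prompt: "Write the documentation you just planned."
    # Assumption: session data from the previous step is still on this runner
    claude_args: |
      --resume ${{ steps.plan.outputs.session_id }}
      --allowedTools "Read,Glob,Grep,Write"
    anthropic_api_key: ${{ secrets.ANTHROPIC_API_KEY }}
```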

## Environment Variables

The action reads the following environment variable, set through the step's `env` block:

| Variable       | Description                                           | Default |
| -------------- | ----------------------------------------------------- | ------- |
| `NODE_VERSION` | Node.js version to use (e.g., '18.x', '20.x', '22.x') | '18.x'  |

Example usage:

```yaml
- name: Run Claude Code with Node.js 20
  uses: anthropics/claude-code-base-action@beta
  env:
    NODE_VERSION: "20.x"
  with:
    prompt: "Your prompt here"
    anthropic_api_key: ${{ secrets.ANTHROPIC_API_KEY }}
```

## Custom Environment Variables

You can pass custom environment variables to Claude Code through the `env` object in `settings`:

```yaml
- name: Deploy with custom environment
  uses: anthropics/claude-code-base-action@beta
  with:
    prompt: "Deploy the application to the staging environment"
    settings: |
      {
        "env": {
          "ENVIRONMENT": "staging",
          "API_BASE_URL": "https://api-staging.example.com",
          "DATABASE_URL": "${{ secrets.STAGING_DB_URL }}",
          "DEBUG": "true",
          "LOG_LEVEL": "debug"
        }
      }
    claude_args: '--allowedTools "Bash(git:*),Read,Glob,Grep"'
    anthropic_api_key: ${{ secrets.ANTHROPIC_API_KEY }}
```

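The `settings` input accepts either inline JSON or a path to a settings JSON file. Values in the `env` object are available during the Claude Code session. Inline JSON can reference GitHub secrets because GitHub expands `${{ ... }}` expressions in the workflow file; expressions inside a separate settings file are not expanded.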
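
A secret that contains a double quote or backslash would break inline JSON when pasted between quotes. One possible workaround is GitHub's `toJSON` expression function, which emits an escaped JSON string including the surrounding quotes. This sketch reuses the `STAGING_DB_URL` secret; the prompt is illustrative.

```yaml
- name: Run Claude Code with a JSON-escaped secret
  uses: anthropics/claude-code-base-action@beta
  with:
    prompt: "Check the staging configuration"
    # toJSON adds the quotes itself, so the expression is left unquoted
    settings: |
      {
        "env": {
          "ENVIRONMENT": "staging",
          "DATABASE_URL": ${{ toJSON(secrets.STAGING_DB_URL) }}
        }
      }
    anthropic_api_key: ${{ secrets.ANTHROPIC_API_KEY }}
```

The escaped form can differ from the stored secret, so do not rely on log masking to hide it.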

## Using Settings Configuration

You can provide Claude Code settings in two ways:

### Option 1: Settings Configuration File

Provide a path to a JSON file containing Claude Code settings:

```yaml
- name: Run Claude Code with settings file
  uses: anthropics/claude-code-base-action@beta
  with:
    prompt: "Your prompt here"
    settings: "path/to/settings.json"
    claude_args: '--allowedTools "Bash(git:*),Read,Glob,Grep"'
    anthropic_api_key: ${{ secrets.ANTHROPIC_API_KEY }}
```

### Option 2: Inline Settings Configuration

Provide the settings configuration directly as a JSON string:

```yaml
- name: Run Claude Code with inline settings
  uses: anthropics/claude-code-base-action@beta
  with:
    prompt: "Your prompt here"
    settings: |
      {
        "model": "claude-opus-4-1-20250805",
        "env": {
          "DEBUG": "true",
          "API_URL": "https://api.example.com"
        },
        "permissions": {
          "allow": ["Bash", "Read"],
          "deny": ["WebFetch"]
        },
        "hooks": {
          "PreToolUse": [{
            "matcher": "Bash",
            "hooks": [{
              "type": "command",
              "command": "echo Running bash command..."
            }]
          }]
        }
      }
    claude_args: '--allowedTools "Bash(git:*),Read,Glob,Grep"'
    anthropic_api_key: ${{ secrets.ANTHROPIC_API_KEY }}
```

The `settings` input supports all Claude Code settings options, including:

- `model`: Override the default model
- `env`: Environment variables for the session
- `permissions`: Tool usage permissions
- `hooks`: Pre/post tool execution hooks
- `includeCoAuthoredBy`: Include co-authored-by in git commits
- And more...

**Note**: The `enableAllProjectMcpServers` setting is always set to `true` by this action to ensure MCP servers work correctly.
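
Because that setting approves the servers declared in the project's `.mcp.json`, a run that should not start them could remove the file from the checkout first. This is a sketch of one option rather than a feature of the action, and it assumes the servers are declared only in `.mcp.json` at the root of the working directory.

```yaml
- name: Drop project MCP servers for this run
  # Assumption: project MCP servers are declared only in ./.mcp.json
  run: rm -f .mcp.json

- name: Run Claude Code without project MCP servers
  uses: anthropics/claude-code-base-action@beta
  with:
    prompt: "Your prompt here"
    claude_args: '--allowedTools "Read,Glob,Grep"'
    anthropic_api_key: ${{ secrets.ANTHROPIC_API_KEY }}
```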

## Using MCP Config

You can provide MCP configuration in two ways:

### Option 1: MCP Configuration File

Provide a path to a JSON file containing MCP configuration:

```yaml
- name: Run Claude Code with MCP config file
  uses: anthropics/claude-code-base-action@beta
  with:
    prompt: "Your prompt here"
    claude_args: |
      --mcp-config "path/to/mcp-config.json"
      --allowedTools "Bash(git:*),Read,Glob,Grep"
    anthropic_api_key: ${{ secrets.ANTHROPIC_API_KEY }}
```

### Option 2: Inline MCP Configuration

Provide the MCP configuration directly as a JSON string:

```yaml
- name: Run Claude Code with inline MCP config
  uses: anthropics/claude-code-base-action@beta
  with:
    prompt: "Your prompt here"
    claude_args: >-
      --mcp-config '{"mcpServers":{"server-name":{"command":"node","args":["./server.js"],"env":{"API_KEY":"your-api-key"}}}}'
      --allowedTools "Bash(git:*),Read,Glob,Grep"
    anthropic_api_key: ${{ secrets.ANTHROPIC_API_KEY }}
```

Whether it comes from a file or inline JSON, the MCP configuration uses this format:

```json
{
  "mcpServers": {
    "server-name": {
      "command": "node",
      "args": ["./server.js"],
      "env": {
        "API_KEY": "your-api-key"
      }
    }
  }
}
```
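
To keep a real API key out of the repository, you could generate this file at runtime from a secret. A minimal sketch, assuming `jq` is available on the runner; the secret name `MCP_API_KEY` is hypothetical.

```yaml
- name: Generate MCP config from a secret
  env:
    MCP_API_KEY: ${{ secrets.MCP_API_KEY }} # Hypothetical secret name
  run: |
    # jq escapes the key and writes the config outside the checkout
    jq -n --arg key "$MCP_API_KEY" \
      '{mcpServers: {"server-name": {command: "node", args: ["./server.js"], env: {API_KEY: $key}}}}' \
      > "$RUNNER_TEMP/mcp-config.json"

- name: Run Claude Code with the generated MCP config
  uses: anthropics/claude-code-base-action@beta
  with:
    prompt: "Your prompt here"
    claude_args: |
      --mcp-config "${{ runner.temp }}/mcp-config.json"
      --allowedTools "Bash(git:*),Read,Glob,Grep"
    anthropic_api_key: ${{ secrets.ANTHROPIC_API_KEY }}
```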

You can combine `--mcp-config` with other arguments such as `--allowedTools`:

```yaml
# Using multiple inputs together
- name: Run Claude Code with MCP and custom tools
  uses: anthropics/claude-code-base-action@beta
  with:
    prompt: "Access the custom MCP server and use its tools"
    claude_args: |
      --mcp-config "mcp-config.json"
      --allowedTools "Bash(git:*),Read,mcp__server-name__custom_tool"
    anthropic_api_key: ${{ secrets.ANTHROPIC_API_KEY }}
```

## Example: PR Code Review

```yaml
name: Claude Code Review

on:
  pull_request:
    types: [opened, synchronize]

jobs:
  code-review:
    runs-on: ubuntu-latest
    permissions:
      contents: read # Check out the code
      pull-requests: write # Post the review comment
    steps:
      - name: Checkout code
        uses: actions/checkout@v6
        with:
          fetch-depth: 0

      - name: Run Code Review with Claude
        id: code-review
        uses: anthropics/claude-code-base-action@beta
        with:
          prompt: "Review the PR changes. Focus on code quality, potential bugs, and performance issues. Suggest improvements where appropriate. Write your review as markdown text."
          claude_args: '--allowedTools "Bash(git diff --name-only HEAD~1),Bash(git diff HEAD~1),Read,Glob,Grep,Write"'
          anthropic_api_key: ${{ secrets.ANTHROPIC_API_KEY }}

      - name: Extract and Comment PR Review
        if: steps.code-review.outputs.conclusion == 'success'
        uses: actions/github-script@v7
        with:
          github-token: ${{ secrets.GITHUB_TOKEN }}
          script: |
            const fs = require('fs');
            const executionFile = '${{ steps.code-review.outputs.execution_file }}';
            const executionLog = JSON.parse(fs.readFileSync(executionFile, 'utf8'));

            // Extract the review content from the execution log.
            // The SDK writes top-level events with `type`; assistant text is nested
            // under `message.content`.
            let review = '';

            // Prefer the final result event when it is available.
            for (let i = executionLog.length - 1; i >= 0; i--) {
              const entry = executionLog[i];
              if (entry?.type === 'result' && typeof entry.result === 'string') {
                review = entry.result;
                break;
              }
            }

            // Fall back to the last assistant text block if no result event was written.
            if (!review) {
              for (let i = executionLog.length - 1; i >= 0; i--) {
                const entry = executionLog[i];
                if (entry?.type !== 'assistant' || !Array.isArray(entry.message?.content)) {
                  continue;
                }

                review = entry.message.content
                  .filter((block) => block?.type === 'text' && typeof block.text === 'string')
                  .map((block) => block.text)
                  .join('\n');

                if (review) {
                  break;
                }
              }
            }

            if (review) {
              await github.rest.issues.createComment({
                issue_number: context.issue.number,
                owner: context.repo.owner,
                repo: context.repo.repo,
                body: "## Claude Code Review\n\n" + review + "\n\n*Generated by Claude Code*"
              });
            }
```

For typed automation output, prefer passing `--json-schema` in `claude_args`
and reading `steps.<id>.outputs.structured_output` instead of parsing the full
execution log.
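
For example, a later step could branch on a typed field with GitHub's `fromJSON` function. This is a sketch: the schema fields `needs_changes` and `summary` and the step ID `review` are hypothetical.

```yaml
- name: Review with structured output
  id: review # Hypothetical step ID
  uses: anthropics/claude-code-base-action@beta
  with:
    prompt: "Review the PR changes and decide whether they need changes."
    # Hypothetical schema with one boolean and one string field
    claude_args: >-
      --json-schema '{"type":"object","properties":{"needs_changes":{"type":"boolean"},"summary":{"type":"string"}},"required":["needs_changes","summary"]}'
      --allowedTools "Bash(git diff HEAD~1),Read,Glob,Grep"
    anthropic_api_key: ${{ secrets.ANTHROPIC_API_KEY }}

- name: Fail when changes are needed
  # Check for empty output first, since fromJSON cannot parse an empty string
  if: steps.review.outputs.structured_output != '' && fromJSON(steps.review.outputs.structured_output).needs_changes
  env:
    SUMMARY: ${{ fromJSON(steps.review.outputs.structured_output).summary }}
  run: |
    echo "$SUMMARY"
    exit 1
```

Passing the summary through `env` keeps model-generated text from being interpreted as shell code.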

Check out additional examples in [`./examples`](./examples).

## Using Cloud Providers

You can authenticate with Claude using any of these methods:

1. Direct Anthropic API (default) - requires an API key, an OAuth token, or workload identity federation
2. Amazon Bedrock - requires OIDC authentication (`use_bedrock`)
3. Google Vertex AI - requires OIDC authentication (`use_vertex`)
4. Microsoft Foundry - uses OIDC authentication (`use_foundry`)

**Note**:

- Bedrock and Vertex AI use OIDC authentication exclusively
- Amazon Bedrock automatically uses cross-region inference profiles for certain models
- For models served through a cross-region inference profile, you must be granted access to the Claude model in every region the profile uses
- The Bedrock API endpoint URL is constructed automatically from the `AWS_REGION` environment variable (e.g., `https://bedrock-runtime.us-west-2.amazonaws.com`)
- You can override the Bedrock API endpoint URL by setting the `ANTHROPIC_BEDROCK_BASE_URL` environment variable
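
Overriding the endpoint might look like this sketch, which assumes AWS credentials were configured in an earlier step. The URL is a hypothetical placeholder for something like an internal gateway.

```yaml
- name: Run Claude Code with a custom Bedrock endpoint
  uses: anthropics/claude-code-base-action@beta
  env:
    AWS_REGION: us-west-2
    # Hypothetical URL; replaces the endpoint derived from AWS_REGION
    ANTHROPIC_BEDROCK_BASE_URL: "https://bedrock-gateway.example.com"
  with:
    prompt: "Your prompt here"
    use_bedrock: "true"
```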

### Model Configuration

Use provider-specific model names based on your chosen provider:

```yaml
# For direct Anthropic API (default)
- name: Run Claude Code with Anthropic API
  uses: anthropics/claude-code-base-action@beta
  with:
    prompt: "Your prompt here"
    claude_args: "--model claude-3-7-sonnet-20250219"
    anthropic_api_key: ${{ secrets.ANTHROPIC_API_KEY }}

# For Amazon Bedrock (requires OIDC authentication)
- name: Configure AWS Credentials (OIDC)
  uses: aws-actions/configure-aws-credentials@v4
  with:
    role-to-assume: ${{ secrets.AWS_ROLE_TO_ASSUME }}
    aws-region: us-west-2

- name: Run Claude Code with Bedrock
  uses: anthropics/claude-code-base-action@beta
  with:
    prompt: "Your prompt here"
    claude_args: "--model anthropic.claude-3-7-sonnet-20250219-v1:0"
    use_bedrock: "true"

# For Google Vertex AI (requires OIDC authentication)
- name: Authenticate to Google Cloud
  uses: google-github-actions/auth@v2
  with:
    workload_identity_provider: ${{ secrets.GCP_WORKLOAD_IDENTITY_PROVIDER }}
    service_account: ${{ secrets.GCP_SERVICE_ACCOUNT }}

- name: Run Claude Code with Vertex AI
  uses: anthropics/claude-code-base-action@beta
  with:
    prompt: "Your prompt here"
    claude_args: "--model claude-3-7-sonnet@20250219"
    use_vertex: "true"
```

## Example: Using OIDC Authentication for AWS Bedrock

This example shows how to use OIDC authentication with AWS Bedrock:

```yaml
- name: Configure AWS Credentials (OIDC)
  uses: aws-actions/configure-aws-credentials@v4
  with:
    role-to-assume: ${{ secrets.AWS_ROLE_TO_ASSUME }}
    aws-region: us-west-2

- name: Run Claude Code with AWS OIDC
  uses: anthropics/claude-code-base-action@beta
  with:
    prompt: "Your prompt here"
    use_bedrock: "true"
    claude_args: |
      --model "anthropic.claude-3-7-sonnet-20250219-v1:0"
      --allowedTools "Bash(git:*),Read,Glob,Grep"
```
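
These steps need an OIDC token, which GitHub only issues to jobs with the `id-token: write` permission. A sketch of the surrounding job, assuming the IAM role already trusts your repository through GitHub's OIDC provider; the job name is illustrative.

```yaml
jobs:
  claude-bedrock: # Hypothetical job name
    runs-on: ubuntu-latest
    permissions:
      contents: read # Check out the code
      id-token: write # Request the GitHub OIDC token for AWS
    steps:
      - uses: actions/checkout@v6

      - name: Configure AWS Credentials (OIDC)
        uses: aws-actions/configure-aws-credentials@v4
        with:
          # Assumption: this role trusts the repository's OIDC subject
          role-to-assume: ${{ secrets.AWS_ROLE_TO_ASSUME }}
          aws-region: us-west-2

      - name: Run Claude Code with AWS OIDC
        uses: anthropics/claude-code-base-action@beta
        with:
          prompt: "Your prompt here"
          use_bedrock: "true"
          claude_args: '--model "anthropic.claude-3-7-sonnet-20250219-v1:0"'
```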

## Example: Using OIDC Authentication for GCP Vertex AI

This example shows how to use OIDC authentication with GCP Vertex AI:

```yaml
- name: Authenticate to Google Cloud
  uses: google-github-actions/auth@v2
  with:
    workload_identity_provider: ${{ secrets.GCP_WORKLOAD_IDENTITY_PROVIDER }}
    service_account: ${{ secrets.GCP_SERVICE_ACCOUNT }}

- name: Run Claude Code with GCP OIDC
  uses: anthropics/claude-code-base-action@beta
  with:
    prompt: "Your prompt here"
    use_vertex: "true"
    claude_args: |
      --model "claude-3-7-sonnet@20250219"
      --allowedTools "Bash(git:*),Read,Glob,Grep"
```
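
A full job also needs the `id-token: write` permission and, most likely, a project and region for Vertex AI. This sketch assumes Claude Code reads them from `ANTHROPIC_VERTEX_PROJECT_ID` and `CLOUD_ML_REGION`; the repository variable `GCP_PROJECT_ID`, the region, and the job name are placeholders to adjust.

```yaml
jobs:
  claude-vertex: # Hypothetical job name
    runs-on: ubuntu-latest
    permissions:
      contents: read # Check out the code
      id-token: write # Request the GitHub OIDC token for Google Cloud
    steps:
      - uses: actions/checkout@v6 # Run before the auth step

      - name: Authenticate to Google Cloud
        uses: google-github-actions/auth@v2
        with:
          workload_identity_provider: ${{ secrets.GCP_WORKLOAD_IDENTITY_PROVIDER }}
          service_account: ${{ secrets.GCP_SERVICE_ACCOUNT }}

      - name: Run Claude Code with GCP OIDC
        uses: anthropics/claude-code-base-action@beta
        env:
          # Assumption: Claude Code reads project and region from these variables
          ANTHROPIC_VERTEX_PROJECT_ID: ${{ vars.GCP_PROJECT_ID }} # Hypothetical variable
          CLOUD_ML_REGION: us-east5 # Placeholder; pick a region that serves your model
        with:
          prompt: "Your prompt here"
          use_vertex: "true"
          claude_args: '--model "claude-3-7-sonnet@20250219"'
```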

## Security Best Practices

**⚠️ IMPORTANT: Never commit API keys directly to your repository! Always use GitHub Actions secrets.**

To securely use your Anthropic API key:

1. Add your API key as a repository secret:

   - Go to your repository's Settings
   - Navigate to "Secrets and variables" → "Actions"
   - Click "New repository secret"
   - Name it `ANTHROPIC_API_KEY`
   - Paste your API key as the value

2. Reference the secret in your workflow:
   ```yaml
   anthropic_api_key: ${{ secrets.ANTHROPIC_API_KEY }}
   ```
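
An unset secret expands to an empty string, and GitHub does not pass repository secrets to workflows triggered by pull requests from forks. As an optional safeguard, a step like this sketch (not part of the action) can fail early without printing the key.

```yaml
- name: Check that the API key secret is available
  env:
    ANTHROPIC_API_KEY: ${{ secrets.ANTHROPIC_API_KEY }}
  run: |
    # Test for an empty value only; never echo the key itself
    if [ -z "$ANTHROPIC_API_KEY" ]; then
      echo "::error::ANTHROPIC_API_KEY is not set"
      exit 1
    fi
```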

**Never do this:**

```yaml
# ❌ WRONG - Exposes your API key
anthropic_api_key: "sk-ant-..."
```

**Always do this:**

```yaml
# ✅ CORRECT - Uses GitHub secrets
anthropic_api_key: ${{ secrets.ANTHROPIC_API_KEY }}
```

This applies to all sensitive values, including API keys, access tokens, and credentials.
We also recommend using short-lived tokens whenever possible.

## License

This project is licensed under the MIT License. See the LICENSE file for details.
